# Commit Commands Plugin

Streamline your git workflow with simple commands for committing, pushing, and creating pull requests.

## Overview

The Commit Commands Plugin automates common git operations to reduce context switching. Instead of running several git commands by hand, use a single slash command for each task: committing, opening a pull request, or cleaning up stale branches.

## Commands

### `/commit`

Creates a git commit with an automatically generated commit message based on staged and unstaged changes.

**What it does:**
1. Analyzes current git status
2. Reviews both staged and unstaged changes
3. Examines recent commit messages to match your repository's style
4. Drafts an appropriate commit message
5. Stages relevant files
6. Creates the commit
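
The steps above roughly correspond to the plain git commands in this minimal sketch. It is an approximation rather than the plugin's actual implementation: `manual_commit` is a hypothetical name, the repository is assumed to have at least one commit, and you supply the message and paths that Claude would otherwise choose.

```bash
# Hypothetical helper: manual_commit <message> <path>...
# Assumption: the repository already has at least one commit (HEAD exists).
manual_commit() {
  message=$1
  shift

  git status --short                # step 1: current status
  git --no-pager diff HEAD          # step 2: staged and unstaged changes to tracked files
  git --no-pager log --oneline -10  # step 3: recent messages, as a style reference

  # Steps 5 and 6: stage the listed paths, then commit everything in the index
  git add -- "$@" || return 1
  git commit -m "$message"
}
```

For example, `manual_commit "fix: handle empty input" src/parser.c` (a made-up message and path) stages that file and leaves other unstaged changes alone.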

**Usage:**
```bash
/commit
```

**Example workflow:**
```bash
# Make some changes to your code
# Then simply run:
/commit

# Claude will:
# - Review your changes
# - Stage the files
# - Create a commit with an appropriate message
# - Show you the commit status
```

**Features:**
- Automatically drafts commit messages that match your repo's style
- Follows conventional commit practices
- Avoids committing files that typically contain secrets (`.env`, `credentials.json`)
- Includes Claude Code attribution in the commit message
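
To double-check the secrets rule yourself, a filename match on the staging area is one simple option. This sketch only covers the two filenames listed above; `staged_secret_files` is a hypothetical helper and not necessarily how the plugin decides what to skip.

```bash
# Hypothetical helper: prints staged files named .env or credentials.json.
# Assumption: matching is by filename only; file contents are not scanned.
# Exits 0 when at least one match is found (grep's exit status).
staged_secret_files() {
  # --diff-filter=d skips deletions, since removing such a file is harmless
  git diff --cached --name-only --diff-filter=d |
    grep -E '(^|/)(\.env|credentials\.json)$'
}
```

Because the exit status reflects a match, it works as a guard: `staged_secret_files && echo "Unstage these files first"`.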

### `/commit-push-pr`

Commits your changes, pushes the branch, and creates a pull request in one step.

**What it does:**
1. Creates a new branch (if currently on `main`)
2. Stages and commits changes with an appropriate message
3. Pushes the branch to `origin`
4. Creates a pull request using `gh pr create`
5. Provides the PR URL
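
Done by hand, the same sequence might look like this minimal sketch. The function name and its arguments are hypothetical, and `gh pr create --fill` stands in for the description Claude writes, so treat it as an approximation of the flow rather than the plugin's code.

```bash
# Hypothetical helper: manual_commit_push_pr <new-branch> <message> <path>...
# Assumptions: the default branch is main and the remote is named origin.
manual_commit_push_pr() {
  new_branch=$1
  message=$2
  shift 2

  # Step 1: branch off only when currently on main
  if [ "$(git rev-parse --abbrev-ref HEAD)" = "main" ]; then
    git checkout -b "$new_branch" || return 1
  fi

  # Step 2: stage the listed paths and commit
  git add -- "$@" || return 1
  git commit -m "$message" || return 1

  # Step 3: push the current branch and set it to track origin
  git push -u origin HEAD || return 1

  # Steps 4 and 5: --fill takes the title and body from the commits; gh prints the PR URL
  gh pr create --fill
}
```

Each step returns early on failure, so a rejected push never leads to a pull request for code that is not on the remote.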

**Usage:**
```bash
/commit-push-pr
```

**Example workflow:**
```bash
# Make your changes
# Then run:
/commit-push-pr

# Claude will:
# - Create a feature branch (if needed)
# - Commit your changes
# - Push to remote
# - Open a PR with summary and test plan
# - Give you the PR URL to review
```

**Features:**
- Analyzes all commits in the branch (not just the latest)
- Creates comprehensive PR descriptions with:
  - Summary of changes (1-3 bullet points)
  - Test plan checklist
  - Claude Code attribution
- Handles branch creation automatically
- Uses GitHub CLI (`gh`) for PR creation
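
Covering every commit in the branch amounts to reading the range between the base branch and `HEAD`. The sketch below assumes `origin/main` as the base and uses a hypothetical `draft_pr_body` helper; it emits one bullet per commit, whereas Claude condenses the changes into 1-3 bullet points.

```bash
# Hypothetical helper: draft_pr_body [base]
# Assumption: the branch was started from origin/main unless another base is given.
draft_pr_body() {
  base=${1:-origin/main}

  printf '## Summary\n'
  # base..HEAD selects commits reachable from HEAD but not from base, oldest first
  git --no-pager log --reverse --format='- %s' "$base..HEAD"

  # Placeholder checklist item to replace with real test steps
  printf '\n## Test plan\n- [ ] Describe how to verify the change\n'
}
```

The output can be passed to the GitHub CLI with `gh pr create --title "My change" --body "$(draft_pr_body)"`.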

**Requirements:**
- GitHub CLI (`gh`) must be installed and authenticated
- Repository must have a remote named `origin`

### `/clean_gone`

Cleans up local branches whose upstream branches have been deleted from the remote repository.

**What it does:**
1. Lists all local branches to find those marked `[gone]` (their upstream branch no longer exists)
2. Identifies and removes worktrees associated with `[gone]` branches
3. Deletes all branches marked as `[gone]`
4. Provides feedback on removed branches
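
One way to sketch these steps with git plumbing is shown here. All three function names are hypothetical, the script is assumed to run from the main worktree, and the plugin may use different commands or flags.

```bash
# Hypothetical helper: prints local branches whose upstream no longer exists
list_gone_branches() {
  git for-each-ref --format='%(refname:short) %(upstream:track)' refs/heads |
    awk '$2 == "[gone]" { print $1 }'
}

# Hypothetical helper: prints the worktree path where a branch is checked out, if any
worktree_for_branch() {
  git worktree list --porcelain |
    awk -v ref="refs/heads/$1" '
      /^worktree / { path = substr($0, 10) }
      $0 == ("branch " ref) { print path }'
}

# Hypothetical helper; assumption: run from the main worktree
clean_gone_sketch() {
  list_gone_branches | while read -r branch; do
    wt=$(worktree_for_branch "$branch")
    if [ -n "$wt" ]; then
      # Fails for the main worktree or a dirty one; keep the branch in that case
      git worktree remove "$wt" || continue
    fi
    # -D deletes even unmerged branches and reports each removal
    git branch -D "$branch"
  done
}
```

The worktree goes first because git refuses to delete a branch that is checked out. The sketch uses `-D` rather than `-d` because squash-merged branches do not count as merged.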

**Usage:**
```bash
/clean_gone
```

**Example workflow:**
```bash
# After PRs are merged and remote branches are deleted
/clean_gone

# Claude will:
# - Find all branches marked as [gone]
# - Remove any associated worktrees
# - Delete the stale local branches
# - Report what was cleaned up
```

**Features:**
- Handles both regular branches and branches checked out in worktrees
- Removes each worktree before deleting its branch
- Shows clear feedback about what was removed
- Reports if no cleanup was needed

**When to use:**
- After merging and deleting remote branches
- When your local branch list is cluttered with stale branches
- During regular repository maintenance

## Installation

This plugin is included in the Claude Code repository. The commands are automatically available when using Claude Code.

## Best Practices

### Using `/commit`
- Review both staged and unstaged changes first, since the command stages files for you
- Let Claude analyze your changes and match your repo's commit style
- Trust the automated message, but verify it's accurate
- Use for routine commits during development

### Using `/commit-push-pr`
- Use when you're ready to create a PR
- Ensure all your changes are complete and tested
- Claude will analyze the full branch history for the PR description
- Review the PR description and edit if needed
- Use when you want to minimize context switching

### Using `/clean_gone`
- Run periodically to keep your branch list clean
- Especially useful after merging multiple PRs
- Safe to run - only removes branches already deleted remotely
- Helps maintain a tidy local repository
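
To see what a cleanup could discard, you can count the commits on each `[gone]` branch that no remote-tracking branch contains. This read-only sketch uses a hypothetical `preview_gone_branches` helper and assumes your remote-tracking branches are up to date.

```bash
# Hypothetical helper: read-only preview, deletes nothing.
# Assumption: git fetch --prune has been run recently.
preview_gone_branches() {
  git for-each-ref --format='%(refname:short) %(upstream:track)' refs/heads |
    awk '$2 == "[gone]" { print $1 }' |
    while read -r branch; do
      # Commits reachable from the branch but from no remote-tracking branch
      count=$(git rev-list --count "refs/heads/$branch" --not --remotes)
      echo "$branch: $count commit(s) not on any remote branch"
    done
}
```

A nonzero count is a prompt to look closer, not proof of lost work: squash and rebase merges rewrite commits, so those branches also report a nonzero count.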

## Workflow Integration

### Quick commit workflow
```bash
# Write code
/commit
# Continue development
```

### Feature branch workflow
```bash
# Develop feature across multiple commits
/commit  # First commit
# More changes
/commit  # Second commit
# Ready to create PR
/commit-push-pr
```

### Maintenance workflow
```bash
# After several PRs are merged
/clean_gone
# Clean workspace ready for next feature
```

## Requirements

- Git must be installed and configured
- For `/commit-push-pr`: GitHub CLI (`gh`) must be installed and authenticated
- The working directory must be a git repository with a remote (named `origin` for `/commit-push-pr`)
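
These requirements can be checked in one pass with something like the sketch below. `check_requirements` is a hypothetical helper; it assumes "configured" means `user.email` is set and that the remote is named `origin`.

```bash
# Hypothetical helper: prints one line per unmet requirement, exits 0 if all are met.
# Assumptions: "configured" means user.email is set; the remote is named origin.
check_requirements() {
  rc=0
  command -v git >/dev/null 2>&1 || { echo "git is not installed"; return 1; }
  git config user.email >/dev/null || { echo "git user.email is not set"; rc=1; }
  git rev-parse --is-inside-work-tree >/dev/null 2>&1 || { echo "not inside a git repository"; rc=1; }
  git remote get-url origin >/dev/null 2>&1 || { echo "no remote named origin"; rc=1; }
  # Only needed for /commit-push-pr; fails if gh is missing or logged out
  gh auth status >/dev/null 2>&1 || { echo "gh is missing or not authenticated"; rc=1; }
  return "$rc"
}
```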

## Troubleshooting

### `/commit` creates empty commit

**Issue**: No changes to commit

**Solution**:
- Ensure you have unstaged or staged changes
- Run `git status` to verify changes exist
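
For a scriptable version of that check, a minimal sketch (with a hypothetical `has_changes` helper) can test whether `git status --porcelain` prints anything.

```bash
# Hypothetical helper: exits 0 if there are staged, unstaged, or untracked changes.
# Files excluded by .gitignore are not listed, so they do not count as changes.
has_changes() {
  [ -n "$(git status --porcelain)" ]
}
```

For example, `has_changes || echo "Nothing to commit"`.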

### `/commit-push-pr` fails to create PR

**Issue**: `gh pr create` command fails

**Solution**:
- Install GitHub CLI: `brew install gh` (macOS) or see [GitHub CLI installation](https://cli.github.com/)
- Authenticate: `gh auth login`
- Ensure the repository has a GitHub remote
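
To confirm the last point, you can inspect the URL of `origin`. This sketch uses a hypothetical `origin_is_github` helper and assumes the repository is hosted on `github.com` rather than a GitHub Enterprise domain.

```bash
# Hypothetical helper: exits 0 if origin points at github.com.
# Assumption: no GitHub Enterprise host or SSH host alias is in use.
origin_is_github() {
  case "$(git remote get-url origin 2>/dev/null)" in
    # Matches HTTPS (github.com/...) and SSH (git@github.com:...) URLs
    *github.com[:/]*) return 0 ;;
    *) return 1 ;;
  esac
}
```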

### `/clean_gone` doesn't find branches

**Issue**: No branches marked as `[gone]`

**Solution**:
- Run `git fetch --prune` to remove stale remote-tracking branches
- A branch shows as `[gone]` only if it tracks a remote branch that has since been deleted
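
Combining the prune with a listing shows which branches git currently considers gone. The `show_gone` name is hypothetical, and the remote is assumed to be `origin`.

```bash
# Hypothetical helper; assumption: the remote is named origin
show_gone() {
  # Drop remote-tracking branches that no longer exist on the remote
  git fetch --prune origin || return 1
  # -vv shows the upstream as [origin/<name>: gone]; LC_ALL=C keeps the text in English
  LC_ALL=C git branch -vv | grep -F ': gone]'
}
```

If a branch you expected is missing from the output, it may have no upstream configured, for example because it was pushed without `-u`.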

## Tips

- **Combine with other tools**: Use `/commit` during development, then `/commit-push-pr` when ready
- **Let Claude draft messages**: Claude reads your recent commit messages and matches their style
- **Regular cleanup**: Run `/clean_gone` weekly to maintain a clean branch list
- **Review before pushing**: Always review the commit message and changes before pushing, and remember that `/commit-push-pr` commits and pushes in one step

## Author

Anthropic (support@anthropic.com)

## Version

1.0.1
