---
description: Cleans up all git branches marked as [gone] (branches that have been deleted on the remote but still exist locally), including removing associated worktrees.
---

## Your Task

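Execute the following bash commands to clean up stale local branches whose upstream branches have been deleted from the remote repository. Git marks a branch as [gone] only after its remote-tracking ref is removed, so run `git fetch --prune` first if the local view of the remote may be out of date.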
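
As background only (not a step to run against the user's repository), here is a minimal sketch of how a branch ends up marked [gone]. It works entirely inside a temporary directory; the branch names `trunk` and `feature-x`, the directory names, and the `demo` identity are hypothetical.

```bash
# Hypothetical throwaway setup: a bare "remote" and a working repository
demo=$(mktemp -d)
git init -q --bare "$demo/remote.git"
git init -q "$demo/work"
git -C "$demo/work" remote add origin "$demo/remote.git"

# Create two hypothetical branches and push them with upstream tracking
git -C "$demo/work" checkout -q -b trunk
git -C "$demo/work" -c user.name=demo -c user.email=demo@example.com \
  commit -q --allow-empty -m "init"
git -C "$demo/work" branch feature-x
git -C "$demo/work" push -q -u origin trunk feature-x

# Delete the branch on the remote side only
git -C "$demo/remote.git" branch -q -D feature-x

# The stale remote-tracking ref still exists locally, so no status is shown yet
before=$(git -C "$demo/work" for-each-ref --format='%(upstream:track)' refs/heads/feature-x)

# Pruning removes origin/feature-x, leaving the local branch without its upstream
git -C "$demo/work" fetch -q --prune
after=$(git -C "$demo/work" for-each-ref --format='%(upstream:track)' refs/heads/feature-x)

echo "before prune: '$before'"  # before prune: ''
echo "after prune: '$after'"    # after prune: '[gone]'
rm -rf "$demo"
```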

## Commands to Execute

1. **First, list branches to identify any with [gone] status**
   Execute this command:
   ```bash
   git branch -v
   ```
   
   Note: A '+' prefix means the branch is checked out in another worktree, which must be removed before the branch can be deleted. A '*' prefix marks the current branch.

2. **Next, identify worktrees that need to be removed for [gone] branches**
   Execute this command:
   ```bash
   git worktree list
   ```

3. **Finally, remove worktrees and delete [gone] branches (handles both regular and worktree branches)**
   Execute this command:
   ```bash
   # Process all [gone] branches, removing '+' prefix if present
   git branch -v | grep '\[gone\]' | sed 's/^[+* ]//' | awk '{print $1}' | while read branch; do
     echo "Processing branch: $branch"
     # Find and remove worktree if it exists
     worktree=$(git worktree list | grep "\\[$branch\\]" | awk '{print $1}')
     if [ ! -z "$worktree" ] && [ "$worktree" != "$(git rev-parse --show-toplevel)" ]; then
       echo "  Removing worktree: $worktree"
       git worktree remove --force "$worktree"
     fi
     # Delete the branch
     echo "  Deleting branch: $branch"
     git branch -D "$branch"
   done
   ```
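
Because `git worktree remove --force` and `git branch -D` can discard uncommitted changes and unmerged commits, a read-only preview may be useful before step 3. This is one possible sketch; the helper names `list_branch_status` and `preview_gone` are hypothetical, and it assumes a Git version that supports `%(worktreepath)`.

```bash
# Hypothetical helper: one tab-separated line per local branch
# Fields: current-branch marker, tracking status, branch name, worktree path
list_branch_status() {
  git for-each-ref \
    --format='%(HEAD)%09%(upstream:track)%09%(refname:lstrip=2)%09%(worktreepath)' \
    refs/heads
}

# Hypothetical helper: read those lines on stdin and print what cleanup would do
preview_gone() {
  awk -F '\t' '
    $2 != "[gone]" { next }                             # ignore every other branch
    $1 == "*" { print "cannot delete current branch: " $3; next }
    $4 != ""  { print "would remove worktree: " $4 }    # only if checked out elsewhere
              { print "would delete branch: " $3 }
  '
}
```

Run it as `list_branch_status | preview_gone`. Splitting on tabs keeps worktree paths that contain spaces intact.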

## Expected Behavior

While executing these commands, you will:

- See a list of all local branches with their status
- Identify and remove any worktrees associated with [gone] branches
- Delete all branches marked as [gone]
- Provide feedback on which worktrees and branches were removed

If no branches are marked as [gone], report that no cleanup was needed.
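
The deletion loop prints nothing when no branch matches, so an explicit count can make the empty case visible. A minimal sketch, where the helper name `report_gone` and its messages are hypothetical:

```bash
# Hypothetical helper: read one tracking status per line on stdin and summarize
report_gone() {
  # "n + 0" prints 0 instead of an empty string when nothing matched
  count=$(awk '$0 == "[gone]" { n++ } END { print n + 0 }')
  if [ "$count" -eq 0 ]; then
    echo "No cleanup needed."
  else
    echo "Found $count [gone] branch(es)."
  fi
}
```

Run it as `git for-each-ref --format='%(upstream:track)' refs/heads | report_gone`, either before cleanup or afterward to confirm nothing was left behind.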

