---
allowed-tools: Bash(git checkout --branch:*), Bash(git add:*), Bash(git status:*), Bash(git push:*), Bash(git commit:*), Bash(gh pr create:*)
description: Commit, push, and open a PR
---

## Context

- Current git status: !`git status`
- Current git diff (staged and unstaged changes): !`git diff HEAD`
- Current branch: !`git branch --show-current`

## Your task

Based on the above changes:

1. Create a new branch if the current branch is `main`
2. Create a single commit with a message that describes the changes
3. Push the branch to `origin`
4. Create a pull request using `gh pr create`
5. You can call multiple tools in a single response. You MUST do all of the above in a single message. Do not use any other tools or take any other actions. Do not send any text or messages besides these tool calls.
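
Steps 1 to 4 can be sketched as the shell sequence below. This is a minimal sketch of the command order, not a script to run verbatim. The function name, variable names, and their values are hypothetical placeholders, and staging everything with `git add -A` is an assumption.

```shell
# Hypothetical placeholders: derive the real values from the context above.
CURRENT_BRANCH="main"
NEW_BRANCH="feature/example-change"
COMMIT_MSG="Describe the change"
PR_TITLE="Describe the change"
PR_BODY="Summary of what changed and why"

# Hypothetical helper that runs steps 1 to 4 and stops at the first failure.
commit_push_pr() {
  # Step 1: branch off only when currently on main.
  if [ "$CURRENT_BRANCH" = "main" ]; then
    git checkout -b "$NEW_BRANCH" || return 1
  fi

  # Step 2: stage all changes (assumption) and record a single commit.
  git add -A || return 1
  git commit -m "$COMMIT_MSG" || return 1

  # Step 3: push the checked-out branch to origin and set its upstream.
  git push -u origin HEAD || return 1

  # Step 4: open the PR; passing a title and body avoids interactive prompts.
  gh pr create --title "$PR_TITLE" --body "$PR_BODY"
}
```

Pushing `HEAD` means the same command works whether or not step 1 created a branch.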
